# Examples

Each of these examples is a complete configuration that you can copy and run.

## Organization

| Example | What it creates | Credential |
| --- | --- | --- |
| [`quickstart`](organization/quickstart/) | A workspace with one member | `org:admin` profile or Admin API key |
| [`federated-ci`](organization/federated-ci/) | A workspace and a service account that GitHub Actions workflows can act as | `org:admin` profile |
| [`federated-ci-gitlab`](organization/federated-ci-gitlab/) | The same for GitLab pipelines | `org:admin` profile |
| [`federated-ci-hcp-terraform`](organization/federated-ci-hcp-terraform/) | The same for HCP Terraform runs on a self-hosted agent | `org:admin` profile |

## Claude Managed Agents

These examples need an API key or profile for the target workspace, except `bedrock`, which needs AWS credentials.

| Example | What it creates |
| --- | --- |
| [`quickstart`](managed-agents/quickstart/) | An environment and an agent |
| [`scheduled-deployment`](managed-agents/scheduled-deployment/) | An agent that runs on a cron schedule |
| [`coding-agent`](managed-agents/coding-agent/) | An agent with MCP servers, a vault, a skill, a memory store, and a custom tool |
| [`multi-agent-team`](managed-agents/multi-agent-team/) | A coordinator agent with two specialists |
| [`multiple-identities`](managed-agents/multiple-identities/) | Resources under three identities, with aliased provider blocks |
| [`bedrock`](managed-agents/bedrock/) | An agent, a memory store, and a memory on Amazon Bedrock |

## Run an example

[Set up a credential](https://platform.claude.com/docs/en/cli-sdks-libraries/sdks/terraform/authentication), then run these commands from the repository root:

```bash
cd examples/managed-agents/quickstart
export TF_VAR_organization_id="<organization ID>" # `ant auth status` shows it
terraform init
terraform apply
```

The `bedrock` example takes the variables `aws_account_id`, `aws_region`, and `agent_role_arn` instead of `organization_id`.
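
A minimal sketch of setting those three variables, assuming you pass them through `TF_VAR_` environment variables as in the quickstart commands. The values are placeholders to replace with your own.

```bash
# Terraform reads TF_VAR_<name> from the environment as the value of variable <name>.
# All three values are placeholders.
export TF_VAR_aws_account_id="<AWS account ID>"
export TF_VAR_aws_region="<AWS region>"
export TF_VAR_agent_role_arn="<agent role ARN>"
```

Then run `terraform init` and `terraform apply` in `examples/managed-agents/bedrock`, from the same shell and with your AWS credentials available.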

State and saved plans contain your configuration in plain text.
See [Keep state and plans safe](https://platform.claude.com/docs/en/cli-sdks-libraries/sdks/terraform/operations#keep-state-and-plans-safe).
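
If you copy an example into your own Git repository, one precaution is to keep these files out of version control. A minimal sketch, assuming local state and saved plans named with a `.tfplan` extension (a naming choice assumed here, since `terraform plan -out` accepts any file name):

```bash
# Append ignore rules to the .gitignore in the current directory.
# The quoted 'EOF' makes the shell write the lines literally.
# Assumption: saved plans use the .tfplan extension.
cat >> .gitignore <<'EOF'

# Terraform state, state backups, and saved plans
*.tfstate
*.tfstate.*
*.tfplan
EOF
```

Ignore rules only stop Git from picking up untracked files. They do not encrypt the files or remove copies that are already committed.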

The files in `resources/` and `provider/` are the snippets shown on the reference pages in [`docs`](../docs).
